<!-- Copyright 2026 Anthropic PBC -->
<!-- SPDX-License-Identifier: Apache-2.0 -->

# Triage reference: deploy-rollout (deep worked example)

> This file shows what a reference looks like **after a quarter's worth of
> incidents**. Yours starts thinner (the other references in this
> directory show the medium shape) and grows by PR as `lessons.md`
> entries graduate into it. Everything below is fictional example content
> from the kit's webshop-CI universe; replace it.
> The extracted-rules section at the bottom is the part of the
> *structure* worth reproducing verbatim: it's where an incident class's
> hard-won lessons end up once your own incidents pay for them.

## Symptoms

- A deploy is stuck: the pipeline says "in progress" far past the usual
  window
- Post-deploy regression: error rate or latency moved right after a rollout
- Deploy-notification silence: the deploys feed went quiet but changes are
  clearly landing (or the reverse: deploys stopped and nobody was told)
- Config that "reverted itself": a manual fix vanished within hours
- A rollout ramp is misbehaving: canary looks fine but the full ramp
  doesn't, or the ramp stalled between steps

## First checks (in order — stop when the timeline explains the symptom)

1. **Timeline first.** From the `deploys` feed and `flags` change history,
   list everything that changed in the 2h before onset: deploys, flag
   ramps, config template changes, infra rollouts. The symptom's onset
   minute is the most discriminating fact you will get all incident; pin it
   from metrics before reading any thread.
   `(sources: {{deploys}}, {{flags}}, {{metrics}})`
2. **Is the deploy pipeline itself healthy?** Distinguish "our change is
   bad" from "the deploy machinery is bad": check the deploy system's own
   error rate and queue, not just your service's.
   `(query: {{metrics}} → deploy.pipeline.state, deploy.queue.age)`
3. **What does the receiver see?** For any "A stopped talking to B"
   symptom (webhooks, notifications, callbacks): read B's access log for
   A's calls *before* theorizing about A. No entries at all is a different
   incident than entries with errors — and the single most common finding
   is a 403 whose identity surprised everyone (see the worked
   investigation below).
   `(query: {{logs}} → receiver access log, filtered to the sender's path)`
4. **Manual-fix-vanished check.** If a hand-applied mitigation
   disappeared, check whether deployment automation re-applied its
   template over it. This cause recurs often enough to deserve its own
   check, and it means the *durable* fix must land in the template; the
   manual path only buys time.
   `(sources: {{deploys}} — template apply events around the vanish time)`
5. **Read one failure in full.** Pull the complete log of one
   representative failed deploy from the log store, not the summary line.
   Deploy "failures" are frequently admission/policy rejections or quota
   errors masquerading as code problems.
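
Checks 1 and 4 are mostly time arithmetic. A minimal sketch, assuming both
feeds have been normalized into a hypothetical `Change` record; the helper
names, the threshold, and the sample events are illustrative, not any real
binding's schema.

```python
from dataclasses import dataclass
from datetime import datetime, timedelta


@dataclass(frozen=True)
class Change:  # hypothetical normalized record for any change feed
    at: datetime
    kind: str  # e.g. "deploy", "flag", "template-apply" (assumed labels)
    summary: str


def pin_onset(samples, threshold):
    """Return the first timestamp whose value exceeds threshold, else None."""
    for at, value in sorted(samples):
        if value > threshold:
            return at
    return None


def build_timeline(onset, *feeds, lookback=timedelta(hours=2)):
    """Merge feeds into (candidates up to onset, changes after onset)."""
    merged = sorted((c for feed in feeds for c in feed), key=lambda c: c.at)
    candidates = [c for c in merged if onset - lookback <= c.at <= onset]
    too_late = [c for c in merged if c.at > onset]  # cannot explain onset
    return candidates, too_late


def applies_between(changes, fixed_at, vanished_at):
    """Template applies that could have overwritten a manual fix."""
    return [c for c in changes
            if c.kind == "template-apply" and fixed_at < c.at <= vanished_at]


# Illustrative data only.
t0 = datetime(2026, 1, 6, 14, 0)
error_rate = [(t0 + timedelta(minutes=m), v)
              for m, v in [(0, 0.4), (1, 0.5), (2, 3.1), (3, 3.4)]]
deploys = [Change(t0 + timedelta(minutes=5), "deploy", "checkout release")]
flags = [Change(t0 + timedelta(minutes=1), "flag", "ramp 10% -> 50%")]

onset = pin_onset(error_rate, threshold=2.0)
candidates, too_late = build_timeline(onset, deploys, flags)
```

In this sample the deploy lands three minutes after the pinned onset, so
only the flag ramp remains a candidate.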

## Correlation table

| If you see | And | It usually means | Then |
|---|---|---|---|
| Deploy "succeeded" but the downstream notification never fired | every prior "end-to-end" test injected downstream of the sender | you have never actually tested the sender — treat the pipeline as unverified from the front door | test from the true entry point before trusting any component *(seen 1×: INC-142; cost 3 false "verified" claims)* |
| Receiver returns 403 on a call that "has the right permissions" | the caller authenticates through a proxy or impersonation hop | the receiver sees the LAST hop's identity, not the originator's — ask "what principal actually arrives?", not "what did I configure?" | pull the receiver's auth log and read the actual identity; fix the grant for that principal, scoped to the one path it needs *(seen 1×: INC-142)* |
| A hand-applied config fix vanished within hours | deployment automation manages that config from a template | automation re-applied the template over the manual change | move the fix into the template; note the manual path buys time only until the next apply *(seen 2×: INC-137, INC-151)* |
| Evidence says something impossible ("the merged fix isn't in the file") | you read it through a cache, a contents API, or a search tool | suspect the measuring instrument before the system: caches serve stale reads; some search tools silently skip files they mis-detect as binary | pin reads to a commit SHA; re-run the search with detection quirks ruled out *(seen 2×: INC-142, INC-155)* |
| Deploy queue drains but a monitoring chart flatlines after every deploy | the metric emits one series per pod and a consumer reads the first series | the consumer is reading a dead pod's last minutes, not the live system | aggregate across series (max/sum) at the query, never index into the series list *(seen 1×: INC-149)* |
| Post-deploy regression, but the deploy diff looks unrelated | a flag ramp advanced in the same window | the flag caused it, not the deploy; either change feed read alone gives a misleading timeline | check `flags` history for the window before blaming the deploy *(seen 2×: INC-133, INC-146)* |
| Rollout stalled between canary and full | the ramp gate reads a metric that stopped emitting (not a metric that went red) | the gate fails closed on missing data — the ramp is waiting on a signal that will never arrive | fix the signal or have a human explicitly decide the step; never treat "no data" as "healthy" *(seen 1×, unverified: INC-158)* |
| Deploys stopped fleet-wide, deploy system healthy | an org-wide policy/admission change in the window | an enforcement layer is rejecting what it used to accept — enforcement fails closed | read the admission log for the named policy; route to the policy owner with the exact rejection line *(seen 1×: INC-144)* |
| "Retry the deploy" fixed it | nothing else changed | you have a race or a dependency blip, not a fix — it will be back | log it as unresolved in lessons.md with the retry noted; a retry that works is evidence, not resolution *(seen 3×: INC-135, INC-140, INC-153)* |
| The deploy that "caused" it happened after the metric moved | onset was pinned from a thread, not from data | human memory dated the onset wrong — re-pin from metrics | re-run the timeline from the metric's first bad minute *(seen 2×: INC-139, INC-146)* |
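
The flatlined-chart row (INC-149) and the stalled-ramp row (INC-158) both
come down to how a consumer handles per-pod series and missing points. A
rough model, assuming each pod's series is a `{minute: value}` dict; the
names and numbers are hypothetical, and a real fix would aggregate in the
metrics query rather than client-side.

```python
from enum import Enum


class Gate(Enum):  # hypothetical gate states
    ADVANCE = "advance"
    HOLD_RED = "hold: metric over limit"
    HOLD_NO_DATA = "hold: no data, needs a signal fix or a human decision"


def aggregate(series_by_pod, minute, how=max):
    """Combine every pod that reported at this minute; None if none did."""
    values = [points[minute] for points in series_by_pod.values()
              if minute in points]
    return how(values) if values else None


def ramp_gate(value, limit):
    """Fail closed on missing data, but report it apart from a red metric."""
    if value is None:
        return Gate.HOLD_NO_DATA
    return Gate.ADVANCE if value < limit else Gate.HOLD_RED


# Illustrative data: the old pod stops emitting once the deploy replaces it.
series = {
    "old-pod": {0: 1.0, 1: 1.1},
    "new-pod": {2: 0.9, 3: 2.5},
}

first_series = next(iter(series.values()))  # the bug: indexes the dead pod
buggy_value = first_series.get(3)           # None, so the chart flatlines
live_value = aggregate(series, 3)           # 2.5, from the live pod
```

Keeping `HOLD_NO_DATA` separate from `HOLD_RED` is the design point: both
stop the ramp, but they call for different next steps.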

## A worked long investigation (journal style)

The incident that produced half the rows above — INC-142, "deploy-status
webhook went dark." Kept here because the *shape* of the investigation
recurs even when the specifics don't.

**Symptom.** The channel that announces deploys went silent on
{{a Tuesday}}; deploys themselves kept landing. A human noticed six days
in ("why is this feed so quiet?") because no alert existed for feed
silence.

**Paper checks — everything that SHOULD make it work, each verified ✅:**

| check | result |
|---|---|
| webhook URL present in the deploy system's config template | ✅ |
| receiver endpoint up (uptime graph flat-green all week) | ✅ |
| receiver's auth config lists the deploy system's service account | ✅ |
| last template apply succeeded | ✅ |

Everything green on paper, zero deliveries observed. This table is the
signature move: when it's all-✅ and the thing still doesn't work, stop
re-checking config and go read what actually arrives.

**The first humbling finding.** "It worked in the end-to-end test,"
except every prior e2e test had injected a payload *downstream* of the
sender ("simulate what the webhook would send"), because triggering a
real deploy in a test was inconvenient. The sender's path had never been
exercised. Three separate "verified ✅" claims in the thread traced back
to tests that bypassed the one path that was broken.
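
A toy model of why such a test stays green, assuming the pipeline reduces
to a send path and a channel; every name here is hypothetical.

```python
def announce(channel, payload):
    """Receiver side (hypothetical): post the payload to the channel."""
    channel.append(payload)


def broken_send_path(channel, payload):
    """Stand-in for a send path whose calls never reach the channel."""


def run_deploy(channel, send):
    """The true entry point: a deploy finishes and invokes the send path."""
    send(channel, {"status": "landed"})


def downstream_check(send):
    """Injects past the sender: `send` is never called."""
    channel = []
    announce(channel, {"status": "landed"})
    return len(channel) == 1


def front_door_check(send):
    """Enters where production does, so `send` is actually exercised."""
    channel = []
    run_deploy(channel, send)
    return len(channel) == 1


false_green = downstream_check(broken_send_path)  # True
honest_red = front_door_check(broken_send_path)   # False
```

The tell is that `downstream_check` returns the same result whatever send
path it is given.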

**The evidence detour.** Mid-investigation, the code search said the
webhook-send call "wasn't in the file" on the deployed revision. That was
impossible, since the call was in the template history. The search tool
had silently skipped the file (mis-detected as binary); a SHA-pinned read
showed the call had been present all along. An hour lost to the
instrument, not the system.
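
A minimal sketch of ruling out the instrument, assuming the template lives
in a git repo. The NUL-byte rule is one common binary-detection heuristic,
assumed here for illustration; the helper names and the sample file are
hypothetical.

```python
import subprocess


def read_at_sha(repo, sha, path):
    """Raw bytes of `path` at commit `sha`, read from the git object store."""
    result = subprocess.run(
        ["git", "-C", repo, "cat-file", "blob", f"{sha}:{path}"],
        check=True,
        capture_output=True,
    )
    return result.stdout


def heuristic_search(blob, needle):
    """Models a tool that skips "binary" files (assumed rule: any NUL byte)."""
    if b"\x00" in blob:
        return False  # skipped silently; looks identical to "no match"
    return needle in blob


def raw_search(blob, needle):
    """Byte-level search with no file-type detection."""
    return needle in blob


# Hypothetical file: one stray NUL byte is enough to hide the call.
blob = b"# header\x00\nsend_webhook(url)\n"
instrument_suspect = (raw_search(blob, b"send_webhook")
                      and not heuristic_search(blob, b"send_webhook"))
```

In practice `blob` would come from `read_at_sha`. On the command line,
`grep -a` and `git grep -a` force binary-looking files to be searched as
text.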

**Root cause.** The receiver's access log (now first check 3, and the one
that should have run on day one) showed the calls arriving all along and
being rejected with 403. The deploy system authenticates through a
forwarding proxy, so the receiver sees the *proxy's* service identity, not
the deploy system's. The grant listed the originator; the principal that
actually arrived had never been granted access. The fix was a grant for
the proxy's identity, deliberately scoped to the single webhook path: the
narrow scope is a security decision, not a convenience.
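
The receiver-side read can be sketched as below, assuming log entries
parse into dicts and grants are `(principal, path)` pairs. The field
names, principals, and paths are all hypothetical.

```python
from collections import Counter


def arrivals(log, path):
    """Count (principal, status) pairs the receiver actually saw on `path`."""
    return Counter((e["principal"], e["status"])
                   for e in log if e["path"] == path)


def diagnose(log, grants, path):
    """Separate "nothing arrived" from "arrived as an ungranted principal"."""
    seen = arrivals(log, path)
    if not seen:
        return "no calls arrived: look at the sender or the network"
    ungranted = sorted({principal for principal, status in seen
                        if status == 403 and (principal, path) not in grants})
    if ungranted:
        return "403 for ungranted principal: " + ", ".join(ungranted)
    return "calls arrive: look past the grant"


# Hypothetical identities and path.
HOOK = "/hooks/deploy-status"
log = [{"path": HOOK, "principal": "proxy-sa", "status": 403}] * 3
grants = {("deploy-sa", HOOK)}  # what was configured: the originator

finding = diagnose(log, grants, HOOK)
fixed_grants = grants | {("proxy-sa", HOOK)}  # one principal, one path
```

Keying the grant on the path matters because everything that routes
through the proxy arrives with the same identity.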

**Verification, through the same door.** Not a unit test of the grant, but
a real deploy triggered from the true entry point and observed end-to-end
into the channel. Then a starter alert on feed silence (>24h quiet while
deploys are landing), so the next regression is caught by a rule, not a
bored human.
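
One way to express that alert condition, as a sketch: the function and
argument names are hypothetical, and a real rule would live in the
alerting system's own query language.

```python
from datetime import datetime, timedelta


def feed_silence_alert(now, last_message_at, deploy_times,
                       max_silence=timedelta(hours=24)):
    """Fire only if the feed is quiet too long AND deploys landed meanwhile."""
    if now - last_message_at <= max_silence:
        return False
    return any(last_message_at < t <= now for t in deploy_times)


# Illustrative timestamps only.
last_message = datetime(2026, 1, 6, 9, 0)
now = last_message + timedelta(hours=30)

dark_feed = feed_silence_alert(
    now, last_message, [last_message + timedelta(hours=4)])  # True
quiet_weekend = feed_silence_alert(now, last_message, [])    # False
```

The deploy timestamps need to come from the deploy system itself, not from
the feed being monitored, or the rule goes dark along with the feed.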

## Known causes

Check `lessons.md` for entries tagged `#deploy-rollout` before
theorizing.

## Proposing a flag ramp (resolution pattern — human executes)

When the proposed fix is "ramp {{flag}} back down," the proposal is a
**plan**, not an action: current %, target %, step size, hold time per
step, the one metric to watch at each hold, and the abort criterion
("checkout error rate not back under 2% within 10 min of the first step →
stop and page the owner"). Claude may read flag state and change history
via the `flags` binding, since flag changes are timeline events exactly
like deploys, but it never changes a flag itself (CLAUDE.md rule 1). After
the human executes each step, verification is the bounded three-check
watch (triage step 9) against the named metric.
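
A minimal sketch of such a plan as data, with a hypothetical `RampPlan`
type and illustrative values. It only renders text for the human and
deliberately has no way to write to a flag.

```python
from dataclasses import dataclass


@dataclass(frozen=True)
class RampPlan:  # hypothetical; one field per item the proposal must state
    flag: str
    current_pct: int
    target_pct: int
    step_pct: int
    hold_min: int
    metric: str
    abort: str

    def steps(self):
        """Percentages to set, in order, ending exactly on the target."""
        if self.step_pct <= 0 or not (
                0 <= self.target_pct < self.current_pct <= 100):
            raise ValueError("not a valid ramp-down")
        middle = range(self.current_pct - self.step_pct,
                       self.target_pct, -self.step_pct)
        return [*middle, self.target_pct]

    def render(self):
        """Human-readable proposal; the human executes every step."""
        lines = [f"Ramp {self.flag}: {self.current_pct}% -> {self.target_pct}%"]
        lines += [f"{i}. set {pct}%, hold {self.hold_min} min, watch {self.metric}"
                  for i, pct in enumerate(self.steps(), start=1)]
        lines.append(f"Abort: {self.abort}")
        return "\n".join(lines)


# Illustrative flag name, percentages, and hold time.
plan = RampPlan(
    flag="example-flag", current_pct=50, target_pct=0, step_pct=20,
    hold_min=10, metric="checkout error rate",
    abort="not under 2% within 10 min of step 1: stop and page the owner",
)
# plan.steps() returns [30, 10, 0]
```

No field has a default, so a proposal missing its abort criterion cannot
be constructed.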

## Escalation

- Deploys blocked fleet-wide, or a regression actively hurting users →
  page-severity per `ONCALL.md`
- One service's deploy stuck, workaround exists → business-hours ping to
  the service owner
- Expected resolution window for a grant/config fix: ~30 min from merge.
  For a template fix: one apply cycle. If the window passes without
  recovery, treat the hypothesis as wrong and return to the first checks,
  this time including the receiver's log.

## Rules this class taught us (the expensive ones)

- **An e2e test must enter the pipeline through the same door production
  traffic does.** If you can't trigger the real sender, record that as a
  known coverage gap, not a green checkmark.
- **Ask "what principal actually arrives?", never "what did I
  configure?"** Identity through proxy chains is what the receiver's log
  says it is.
- **Verify the fix with the same tools that found the bug.** A pass from a
  different tool supports a different claim.
- **Suspect the instrument before the system** when evidence says
  something impossible.
- **Enforcement layers fail closed, enrichment layers fail open.**
  Fail-closed layers produce the most misleading errors in the chain,
  because a degraded dependency looks like a rejection, so name which
  dependency degraded.
- **Automation will re-apply its template over your manual fix.** Manual
  mitigation buys time; only the template version is real.
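
The fail-closed / fail-open rule can be sketched as below, assuming each
layer calls one dependency that may be down; the exception type, function
names, and dependency names are hypothetical.

```python
class DependencyDown(Exception):
    """Hypothetical error carrying the name of the degraded dependency."""


def admit(deploy, policy_check):
    """Enforcement: reject on outage, but name what degraded."""
    try:
        allowed = policy_check(deploy)
    except DependencyDown as exc:
        return False, f"blocked: {exc} unavailable (not a policy verdict)"
    return allowed, "allowed" if allowed else "denied by policy"


def enrich(deploy, lookup_owner):
    """Enrichment: carry on without the extra field, and record the gap."""
    try:
        return {**deploy, "owner": lookup_owner(deploy)}
    except DependencyDown as exc:
        return {**deploy, "degraded": str(exc)}


def down(name):
    """Build a stand-in dependency that always fails."""
    def call(_deploy):
        raise DependencyDown(name)
    return call


deploy = {"service": "checkout"}
allowed, reason = admit(deploy, down("policy-store"))
enriched = enrich(deploy, down("owner-directory"))
```

If the outage and the real denial shared one message, the responder would
go hunting for a policy change that never happened.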
