<!-- Copyright 2026 Anthropic PBC -->
<!-- SPDX-License-Identifier: Apache-2.0 -->

# Triage reference: merge-queue (worked example)

> Fictional example content in the kit's webshop-CI universe — your
> `oncall-setup` Mine phase drafts the real one from your own incident
> history in this structure: Symptoms · First checks · Correlation table
> (every row with provenance) · Known causes · Escalation. Delete this
> file if your on-call doesn't have this failure class.

## Symptoms

- PRs stuck in the queue; queue depth growing
- Queue moving but slowly (wait time elevated, throughput near normal)
- Queue empty but merges still not landing on the target branch
- One PR cycling: repeatedly evicted and re-queued

## First checks (in order — stop when the timeline explains the symptom)

1. **Depth vs. throughput.** Depth growing with normal throughput is an
   arrival wave; depth growing with falling throughput is a real stall.
   `(query: {{metrics}} → mq.depth, mq.merges_per_hour, last 6h vs yesterday)`
2. **Is the head stuck?** The queue processes in order, so one unmergeable
   head PR blocks everything behind it and looks like a systemic stall.
   Check the head PR's own status and how long it has been at the head.
3. **Timeline.** What changed in the window: pipeline-definition merges,
   CI-infra deploys, flag ramps, runner capacity events.
   `(sources: {{deploys}}, {{flags}}, {{code}})`
4. **Merge wave check.** High commits/hr plus a latest trunk build that
   finished green is a wave, not an incident: say so and stop. If that
   build is still running, you don't know yet, because the absence of
   failures on an unfinished build proves nothing.
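
Checks 1 and 4 are the mechanical ones, so here is a minimal sketch of
both. The function names, the build-state strings, and the throughput ratio
are assumptions for illustration; the checks above don't define "normal",
so calibrate that against your own baselines. The commit-rate threshold is
the merge-wave value from the worked example in `ONCALL.md`.

```python
# Assumed threshold (hypothetical): tune against your own history.
NORMAL_THROUGHPUT_RATIO = 0.8  # >= 80% of yesterday counts as "normal"
# From the ONCALL.md worked example: a merge wave is >30 commits/hr.
HIGH_COMMITS_PER_HOUR = 30


def depth_vs_throughput(depth_start: int, depth_now: int,
                        merges_per_hour: float, baseline: float) -> str:
    """Check 1: compare mq.depth trend with mq.merges_per_hour vs yesterday."""
    if depth_now <= depth_start:
        return "depth not growing"
    if merges_per_hour >= NORMAL_THROUGHPUT_RATIO * baseline:
        return "arrival wave"
    return "stall"


def merge_wave_check(commits_per_hour: float,
                     trunk_build: str) -> str:
    """Check 4: trunk_build is assumed to be 'green', 'red', or 'running'."""
    if commits_per_hour <= HIGH_COMMITS_PER_HOUR:
        return "not a wave"
    if trunk_build == "running":
        # An unfinished build proves nothing, so give no verdict yet.
        return "unknown"
    if trunk_build == "green":
        return "wave"
    # High commit rate with a failed build: keep investigating.
    return "not a wave"
```

`"unknown"` is deliberately a separate result rather than a soft "wave", so
a running build can never close the investigation.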

## Correlation table

| If you see | And | It usually means | Then |
|---|---|---|---|
| Depth growing, throughput near zero | head PR failing the same required check repeatedly | stuck head — one PR masquerading as a systemic stall | propose evicting the head PR (human acts); depth should drain at the usual rate *(seen 3×: INC-104, INC-116, INC-126)* |
| Wait time elevated across the board | runner queue age also elevated | capacity, not the queue — route to runner-infra | load `runner-infra.md`; don't tune the queue *(seen 2×: INC-109, INC-121)* |
| Queue drains but target branch doesn't advance | the post-merge pipeline (not the queue) is failing | the queue did its job; the stall is downstream | investigate the target branch's pipeline as its own incident *(seen 1×: INC-130)* |
| One PR evicted repeatedly | its base branch is moving fast during a high-merge-rate window | rebase churn: the PR keeps going stale before it can merge | suggest the author merge during a quieter window; not an infra incident *(seen 1×, unverified: INC-119)* |
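
One way to read the table: a row applies only when both its "If you see"
and "And" signals are present, and its provenance says how much to trust
it. A minimal sketch, where the signal names, the `Row` type, and the
ranking rule (verified first, then most often seen) are assumptions; the
causes and incident IDs come from the table.

```python
from typing import List, NamedTuple, Set, Tuple


class Row(NamedTuple):
    """Hypothetical encoding of one correlation-table row."""
    see: str
    also: str
    means: str
    incidents: Tuple[str, ...]
    verified: bool = True


# Signal names are illustrative labels, not real metric names.
TABLE = [
    Row("depth_up_throughput_near_zero", "head_failing_same_check",
        "stuck head", ("INC-104", "INC-116", "INC-126")),
    Row("wait_time_elevated", "runner_queue_age_elevated",
        "capacity", ("INC-109", "INC-121")),
    Row("drains_but_branch_stuck", "post_merge_pipeline_failing",
        "downstream stall", ("INC-130",)),
    Row("one_pr_evicted_repeatedly", "high_merge_rate_window",
        "rebase churn", ("INC-119",), verified=False),
]


def match(signals: Set[str]) -> List[Row]:
    """Return rows whose two signals are both present, best-supported first."""
    hits = [r for r in TABLE if r.see in signals and r.also in signals]
    # Assumed ranking: verified rows first, then by number of incidents.
    return sorted(hits, key=lambda r: (r.verified, len(r.incidents)),
                  reverse=True)
```

A match is a hypothesis to confirm ("usually means"), and a single signal
on its own matches nothing.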

## Known causes

Check `lessons.md` for entries tagged `#merge-queue` before theorizing.

## Escalation

- Queue fully stalled and depth climbing → page-severity per `ONCALL.md`
- Elevated wait during a visible merge wave → morning log, no page
- Expected resolution window after evicting a stuck head: one queue cycle
  (~15 min). If depth hasn't started draining by then, the head wasn't the
  cause; go back to first checks and treat capacity as a live suspect.
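
The rules above can be sketched as two small decisions. The function names
and the boolean inputs are assumptions; `ONCALL.md` remains the source of
truth for severity, including cases the list doesn't cover.

```python
QUEUE_CYCLE_MINUTES = 15  # one queue cycle, approximate


def escalation(fully_stalled: bool, depth_climbing: bool,
               wait_elevated: bool, merge_wave_visible: bool) -> str:
    """Hypothetical helper: map observed state to an escalation level."""
    if fully_stalled and depth_climbing:
        return "page"
    if wait_elevated and merge_wave_visible:
        return "morning log"
    # Anything else: apply the ONCALL.md paging criteria; what doesn't trip
    # them is logged to lessons.md for the morning sitrep.
    return "check ONCALL.md paging criteria"


def after_eviction(minutes_since: float, depth_draining: bool) -> str:
    """Hypothetical helper: judge whether evicting the head PR worked."""
    if depth_draining:
        return "draining"
    if minutes_since < QUEUE_CYCLE_MINUTES:
        return "wait"
    # A full cycle passed with no drain: the head wasn't the cause.
    return "first checks, suspect capacity"
```

The page rule is evaluated first so that a visible wave can't downgrade a
queue that is fully stalled.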
