<!-- Copyright 2026 Anthropic PBC -->
<!-- SPDX-License-Identifier: Apache-2.0 -->

# Triage reference: runner-infra (worked example)

> Fictional example content from the kit's webshop-CI universe. The Mine
> phase of `oncall-setup` drafts the real file from your own incident
> history in this structure: Symptoms · First checks · Correlation table
> (every row with provenance) · Known causes · Escalation. Delete this
> file if your on-call doesn't have this failure class.

## Symptoms

- Jobs queued but not starting; queue age climbing
- Jobs starting then dying mid-run (OOM, disk, network)
- One runner class unhealthy while others are fine
- Capacity errors from the cloud provider (instance type unavailable)

## First checks (in order — stop when the timeline explains the symptom)

1. **Scope by runner class.** All classes or one? A single unhealthy
   class points at that class's image, instance type, or pool config;
   trouble across all classes points at the scheduler or the provider.
   `(query: {{metrics}} → runner.queue_age by class, runner.available by class)`
2. **Provider stockout check.** Capacity errors from the provider mean
   the machine type is unavailable, so builds are slow, not broken. This
   is an *overcast* fact to communicate, not a bug to fix.
   `(query: {{logs}} → provisioning errors, last 2h)`
3. **Timeline.** List the runner-image updates, pool-size changes, and
   scheduler deploys that landed in the incident window.
   `(sources: {{deploys}}, {{code}} — runner-image and pool config paths)`
4. **Read one dead job honestly.** Read the full log, not the summary.
   OOM and disk-full pass for test failures as easily as they pass for
   "runner flakiness".
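
The scoping check can be sketched as a small classifier over
`runner.queue_age` per class. A minimal sketch, assuming you have already
pulled the ages in minutes; the function name, the class names, the
numbers, and the 15-minute threshold are all hypothetical. Returning
`inconclusive` for the cases this file doesn't cover is also an
assumption.

```python
from typing import List, Mapping, Tuple


# Hypothetical helper; the default threshold is an assumption.
def scope(queue_age_min: Mapping[str, float],
          threshold_min: float = 15) -> Tuple[str, List[str]]:
    """Return (scope, unhealthy classes) from per-class queue ages."""
    unhealthy = sorted(
        name for name, age in queue_age_min.items() if age > threshold_min
    )
    if not unhealthy:
        return "none", unhealthy
    if len(queue_age_min) == 1:
        # Assumption: with a single class, "one" and "all" look identical.
        return "inconclusive", unhealthy
    if len(unhealthy) == len(queue_age_min):
        return "all-classes", unhealthy  # suspect scheduler or provider
    if len(unhealthy) == 1:
        return "one-class", unhealthy  # suspect image, type, pool config
    # Assumption: several-but-not-all has no rule, so keep investigating.
    return "inconclusive", unhealthy


# Made-up class names and queue ages.
print(scope({"linux-small": 3, "linux-large": 48, "gpu": 5}))
# → ('one-class', ['linux-large'])
```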
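
A quick scan can tell you where to start reading in a long dead-job log.
A minimal sketch, assuming Linux runners; the pattern list is a starting
guess to adapt to your own logs, and the helper name and sample log are
made up.

```python
import re
from typing import List, Tuple

# Assumed signatures; extend them from your own incident logs.
SIGNATURES = {
    "disk-full": re.compile(r"No space left on device|ENOSPC"),
    "oom": re.compile(r"Out of memory|OOMKilled", re.IGNORECASE),
    # 137 = 128 + SIGKILL (9): consistent with OOM, but not proof of it.
    "sigkill": re.compile(r"exit code 137\b", re.IGNORECASE),
}


# Hypothetical helper.
def infra_hits(log_text: str) -> List[Tuple[int, str]]:
    """Return (line number, label) for each signature match, in log order."""
    hits = []
    for lineno, line in enumerate(log_text.splitlines(), start=1):
        for label, pattern in SIGNATURES.items():
            if pattern.search(line):
                hits.append((lineno, label))
    return hits


# Made-up log: the last line blames a test, the cause is one line earlier.
sample = (
    "running checkout tests\n"
    "write failed: No space left on device\n"
    "FAILED checkout_test\n"
)
print(infra_hits(sample))  # → [(2, 'disk-full')]
```

An empty result clears nothing: a killed process may not get to log
anything, so the scan points you into the full log rather than replacing
it.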

## Correlation table

| If you see | And | It usually means | Then |
|---|---|---|---|
| Queue age climbing, available count normal | a scheduler deploy in the window | scheduler regression: capacity exists but isn't being assigned | propose rolling back the scheduler deploy *(seen 1×: INC-113)* |
| One class OOMing | its image was updated in the window | the new image raised the memory floor | propose pinning the previous image; route to the image owner *(seen 2×: INC-108, INC-122)* |
| Provider capacity errors | one instance type only, others fine | stockout: the provider is out of that machine type | communicate (overcast, not stormy); propose a fallback instance type if policy names one *(seen 2×: INC-111, INC-128)* |
| A capacity chart flatlines after every deploy | the metric emits one series per pod and a consumer reads the first series | the consumer is reading a dead pod's last minutes, not the live fleet | aggregate across series (max/sum) in the query; never index into the series list *(seen 1×: INC-149)* |
| Jobs dying at a consistent wall-clock time | a cron (cleanup, image GC) fires at that time | the cron is killing or starving live jobs | correlate job death times with the cron schedule; propose rescheduling it *(seen 1×, unverified: INC-125)* |
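
The flatline row is easier to recognize once you see both reads side by
side. A minimal sketch, assuming each series is a minute-to-value mapping
and every pod reports the same fleet-wide number; the helper names and
values are hypothetical. The real fix belongs in the metrics query; this
only models it.

```python
from typing import Callable, Dict, List, Optional

Series = Dict[int, float]  # assumed shape: minute -> reported capacity


# Hypothetical buggy consumer: trusts whichever series comes first.
def read_first(series: List[Series], minute: int) -> Optional[float]:
    return series[0].get(minute)


# Hypothetical fixed consumer: aggregates every series with a sample.
def read_fleet(series: List[Series], minute: int,
               agg: Callable[[List[float]], float] = max) -> Optional[float]:
    values = [s[minute] for s in series if minute in s]
    return agg(values) if values else None


# Made-up deploy: the old pod stops after minute 2, the new one starts at 2.
old_pod = {0: 40, 1: 40, 2: 40}
new_pod = {2: 42, 3: 42, 4: 45}
pods = [old_pod, new_pod]

print(read_first(pods, 4))  # → None
print(read_fleet(pods, 4))  # → 45
```

Pick the aggregate by what each pod reports: `sum` when each pod reports
its own share, `max` when each reports the fleet total. Here `sum` would
double-count the overlap at minute 2 (40 + 42 = 82).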
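
One way to test the cron row is to measure what share of job deaths fall
shortly after the cron fires. A minimal sketch, assuming a once-daily
cron and timestamps in the same timezone as its schedule; the helper
names, the 15-minute window, and the times are hypothetical.

```python
from datetime import datetime, time
from typing import Sequence

MINUTES_PER_DAY = 24 * 60


# Hypothetical helper; the modulo handles crons that fire near midnight.
def minutes_after(death: datetime, cron: time) -> int:
    death_min = death.hour * 60 + death.minute
    cron_min = cron.hour * 60 + cron.minute
    return (death_min - cron_min) % MINUTES_PER_DAY


# Hypothetical helper; the default window is an assumption.
def share_after_cron(deaths: Sequence[datetime], cron: time,
                     window_min: int = 15) -> float:
    """Fraction of deaths within window_min minutes after the cron fires."""
    if not deaths:
        return 0.0
    near = sum(minutes_after(d, cron) < window_min for d in deaths)
    return near / len(deaths)


# Made-up death times against a made-up 23:55 cleanup cron.
deaths = [
    datetime(2026, 1, 5, 23, 58),
    datetime(2026, 1, 7, 0, 4),
    datetime(2026, 1, 7, 23, 56),
    datetime(2026, 1, 8, 14, 20),
]
print(share_after_cron(deaths, time(23, 55)))  # → 0.75
```

Deaths spread evenly over the day would land in a 15-minute window about
15 / 1440 ≈ 1% of the time. A much higher share is correlation, not
proof: check that job volume doesn't also spike at that hour.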

## Known causes

Check `lessons.md` for entries tagged `#runner-infra` before theorizing.
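
A minimal sketch of that lookup, returning the lines that carry the tag;
the helper name and sample entries are made up.

```python
import re
from typing import List


# Hypothetical helper.
def lines_tagged(text: str, tag: str) -> List[str]:
    """Return the lines containing the whole tag, not a longer one."""
    pattern = re.compile(rf"(?<![\w-]){re.escape(tag)}(?![\w-])")
    return [line for line in text.splitlines() if pattern.search(line)]


# Made-up stand-in for the contents of lessons.md.
lessons = (
    "entry one #runner-infra\n\n"
    "entry two #runner-infra-old\n\n"
    "entry three #other\n"
)
print(lines_tagged(lessons, "#runner-infra"))
# → ['entry one #runner-infra']
```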

## Escalation

- All classes down or queue age blocking every merge → page-severity per
  `ONCALL.md`
- Provider stockout → business-hours ping + status communication; paging
  won't make machines exist
- Expected resolution window for an image pin: one pool recycle (~20
  min). If jobs still die on the pinned image, the image wasn't the
  cause; go back to first checks with the scheduler as a suspect.
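
The image-pin rule can be sketched as a three-way verdict. A minimal
sketch, assuming you can tell which image each dead job ran on; the
function name, verdict strings, image tags, and times are hypothetical,
and the 20 minutes is the approximate recycle time above.

```python
from datetime import datetime, timedelta
from typing import Sequence

POOL_RECYCLE = timedelta(minutes=20)  # approximate, per the bullet above


# Hypothetical helper. Assumption: one image tag per job that died
# since the pin was applied.
def pin_verdict(pinned_image: str, pinned_at: datetime, now: datetime,
                dead_job_images: Sequence[str]) -> str:
    if pinned_image in dead_job_images:
        return "image-not-cause"  # back to first checks
    if now - pinned_at < POOL_RECYCLE:
        return "wait"  # runners may still be on the suspect image
    return "pin-holding"


# Made-up case: 10 minutes in, only suspect-image jobs have died.
pinned_at = datetime(2026, 1, 5, 9, 0)
now = datetime(2026, 1, 5, 9, 10)
print(pin_verdict("img-prev", pinned_at, now, ["img-new"]))  # → wait
```

Filtering by image matters because runners that haven't recycled yet
still carry the suspect image, and their deaths say nothing about the
pin.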
