<!-- Copyright 2026 Anthropic PBC -->
<!-- SPDX-License-Identifier: Apache-2.0 -->

# Triage reference: test failures (worked example)

> A worked reference file. The references in this directory show how such a
> file grows: this one and its siblings are the medium size you reach a few
> weeks in, while `deploy-rollout.md` shows what a quarter's worth of
> accumulated incidents looks like. The Mine phase of `oncall-setup` drafts
> real ones from your own incident history in this same structure.
> Everything below is fictional example content; replace it.

## Symptoms

- Tests failing across unrelated PRs (not just one branch)
- Tests that *should* run are silently not running (a coverage gap, easy to miss because the pipeline stays green)
- A single test flaking at an elevated rate
- CI green locally, red in the pipeline (or vice versa)

## First checks (in order — stop when the timeline explains the symptom)

1. **Scope it.** From the metrics source, compare failure rate by pipeline over
   the last 6h with the same window yesterday. One pipeline or all? One test or many?
   `(query: {{metrics}} → ci.test.failure_rate by pipeline)`
2. **Timeline.** When did the rate move? List everything that changed in the
   preceding 2h: deploys of CI-infrastructure services, config/flag changes,
   merges to the pipeline definitions, runner-image updates.
   `(sources: {{deploys}}, {{code}} — recent merges to ci/ paths)`
3. **Silent-skip check.** If the report is "tests not running": diff the set
   of tests executed on the last good build vs. the current one. A shrinking
   executed-set with a green pipeline is a skip/filter bug, not a test bug.
4. **Read one failure in full.** Pull the complete log of one representative
   failure from the log store, not just the summary line. Infra failures
   (OOM, timeout, image pull) often masquerade as test failures.
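
The four checks can be sketched as small functions over data you have already pulled from your sources. This is a minimal sketch: the function names, input shapes, the 5-point jump threshold, the `deleted` parameter, and the log patterns are all assumptions, so adapt them to what your metrics and log stores actually return.

```python
import re
from datetime import datetime, timedelta


def pipelines_with_rate_jump(now, yesterday, min_jump=0.05):
    """Check 1 (hypothetical helper): pipelines whose failure rate rose.

    Both arguments map pipeline name -> failure rate (0.0 to 1.0) for the
    same 6h window. The 0.05 threshold is an assumption.
    """
    return sorted(
        name for name, rate in now.items()
        if rate - yesterday.get(name, 0.0) >= min_jump
    )


def changes_before(rate_moved_at, changes, window=timedelta(hours=2)):
    """Check 2 (hypothetical helper): (timestamp, description) pairs in the
    window preceding the rate move, newest first."""
    start = rate_moved_at - window
    return sorted(
        (c for c in changes if start <= c[0] <= rate_moved_at), reverse=True
    )


def silently_skipped(last_good, current, deleted=()):
    """Check 3 (hypothetical helper): tests that ran on the last good build,
    did not run now, and were not removed on purpose (`deleted`)."""
    return sorted(set(last_good) - set(current) - set(deleted))


# Check 4: assumed log patterns; extend them with what your runners emit.
INFRA_SIGNATURES = {
    "oom": re.compile(r"OOMKilled|out of memory", re.IGNORECASE),
    "timeout": re.compile(r"timed out|deadline exceeded", re.IGNORECASE),
    "image pull": re.compile(r"ImagePullBackOff|ErrImagePull", re.IGNORECASE),
}


def infra_hints(full_log):
    """Names of the infra signatures found anywhere in the full log."""
    return [name for name, pat in INFRA_SIGNATURES.items() if pat.search(full_log)]


# Fictional example: only the flag change falls inside the 2h window.
moved = datetime(2026, 1, 5, 12, 0)
recent = changes_before(moved, [
    (moved - timedelta(hours=3), "runner image update"),
    (moved - timedelta(minutes=10), "skip flag change"),
])
print([desc for _, desc in recent])  # ['skip flag change']
```

A match from `infra_hints` is a prompt to keep reading the log, not a verdict: a test can time out because of its own bug.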

## Correlation table

Mined "if you see X and Y, it means Z" rows. Every row carries provenance;
rows marked unverified are hypotheses, not conclusions.

| If you see | And | It usually means | Then |
|---|---|---|---|
| Executed-test count dropped | a skip/filter config or flag changed in the window | the filter change is over-matching — tests silently skipped | propose reverting the filter change; verify executed-count recovers *(seen 3×: INC-101, INC-118, INC-131)* |
| Failures across all pipelines simultaneously | a runner-image or shared-dependency update in the window | environment regression, not test regression | propose pinning the previous image *(seen 2×: INC-107, INC-124)* |
| One test flaking >10% | its history shows flakes clustered on one runner class | resource contention on that runner class | route to runner-infra owner; suggest temporary skip with expiry *(seen 1×, unverified: INC-129)* |
| Green locally, red in CI | test reads wall-clock or network | hermeticity bug in the test | route to test owner via CODEOWNERS; not an infra incident *(seen 2×: INC-112, INC-127)* |
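
The flake row needs a working definition of "clustered on one runner class". One possible reading is sketched here: the test flakes above 10% overall, and the worst class flakes at several times the rate of all other classes combined. The function name, the `(runner_class, flaked)` input shape, and the 3× ratio are assumptions.

```python
from collections import Counter


def flake_cluster(runs, flake_threshold=0.10, cluster_ratio=3.0):
    """Hypothetical helper: return the runner class flakes cluster on, or None.

    `runs` is a list of (runner_class, flaked) pairs for one test.
    `cluster_ratio` is an assumed cutoff, not a mined value.
    """
    total = Counter(cls for cls, _ in runs)
    flaked = Counter(cls for cls, did_flake in runs if did_flake)
    flakes = sum(flaked.values())

    # "If you see": overall flake rate must exceed the threshold.
    if not runs or flakes / len(runs) <= flake_threshold:
        return None

    worst = max(total, key=lambda cls: flaked[cls] / total[cls])
    other_runs = len(runs) - total[worst]
    if other_runs == 0:
        return None  # only one class ran the test, so there is no comparison

    # "And": the worst class's rate must stand well above the pooled rest.
    worst_rate = flaked[worst] / total[worst]
    other_rate = (flakes - flaked[worst]) / other_runs
    return worst if worst_rate >= cluster_ratio * other_rate else None


# Fictional history: 15/50 flakes on "small", 1/50 on "large".
history = ([("small", True)] * 15 + [("small", False)] * 35
           + [("large", True)] + [("large", False)] * 49)
print(flake_cluster(history))  # small
```

Comparing rates rather than raw counts matters because the class that runs most jobs collects most flakes even when nothing is wrong with it. With only a handful of runs per class, treat the result as a hypothesis, like the unverified row itself.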

## Known causes

Check `lessons.md` for entries tagged `#test-failures` before theorizing —
the same three causes account for most repeats.
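
A minimal sketch of that lookup, assuming each entry in `lessons.md` starts with a `## ` heading and carries its tags inline. That layout and the function name are assumptions; adjust the split if your file is organized differently.

```python
import re


def entries_tagged(text, tag="#test-failures"):
    """Hypothetical helper: return whole entries that carry `tag`."""
    # Assumed layout: a new entry begins at every line starting with "## ".
    entries = re.split(r"(?m)^(?=## )", text)
    # The lookahead stops "#test-failures" matching "#test-failures-old".
    pattern = re.compile(re.escape(tag) + r"(?![\w-])")
    return [e.strip() for e in entries if e.startswith("## ") and pattern.search(e)]
```

Pass it the file contents, for example `entries_tagged(Path("lessons.md").read_text())` with `Path` from `pathlib`. Returning whole entries keeps the cause and fix next to the tag.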

## Escalation

- Broad + blocking merges → this is a page-severity incident per `ONCALL.md`
- Single-test flake → business-hours ping to the owning team, not a page
- Expected resolution window for filter/config reverts: ~30 min. If the
  executed-count hasn't recovered by then, the reverted change was not the
  cause. Go back to first checks with the skipped set ruled *in* rather than
  out: the tests are still being skipped, so look for a different trigger.
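
The revert window amounts to a three-way decision, sketched here. The function name and status strings are hypothetical, and taking the last good build's executed-count as the recovery baseline is an assumption.

```python
from datetime import datetime, timedelta


def revert_status(reverted_at, now, baseline_count, current_count,
                  window=timedelta(minutes=30)):
    """Hypothetical helper: what to do after a filter/config revert.

    `baseline_count` is assumed to be the executed-count of the last good build.
    """
    if current_count >= baseline_count:
        return "recovered"
    if now - reverted_at < window:
        return "waiting"  # still inside the ~30 min window
    return "back to first checks"  # window elapsed without recovery


reverted = datetime(2026, 1, 5, 12, 0)
print(revert_status(reverted, reverted + timedelta(minutes=45), 1200, 950))
# back to first checks
```

Read `current_count` from a build that started after the revert landed; an earlier build still reflects the old filter.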
